# Connectors

## How tool references work

Plugin files use `~~category` as a placeholder for whatever tool the user connects in that category. For example, `~~data warehouse` might mean Snowflake, BigQuery, or any other warehouse with an MCP server.
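
A minimal sketch of the placeholder idea, assuming it is modeled as plain text substitution (this file does not say how placeholders are actually resolved). The `CONNECTED` mapping, the `resolve_placeholders` helper, and the sample sentence are hypothetical.

```python
import re

# Assumption: hypothetical record of the tool the user connected per category.
CONNECTED = {"data warehouse": "BigQuery", "notebook": "Hex"}


def resolve_placeholders(text, connected):
    """Hypothetical helper: replace each known ~~category with its tool name."""
    if not connected:
        return text
    # Category names can contain spaces, so match only the known names,
    # longest first, instead of guessing where a placeholder ends.
    names = sorted(connected, key=len, reverse=True)
    pattern = re.compile("~~(" + "|".join(re.escape(n) for n in names) + r")\b")
    return pattern.sub(lambda match: connected[match.group(1)], text)


step = "Run the query in ~~data warehouse and chart it in ~~notebook."
print(resolve_placeholders(step, CONNECTED))
# Run the query in BigQuery and chart it in Hex.
```

In this sketch, a placeholder for a category with no connected tool is left unchanged, so the missing connection stays visible.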

Plugins are **tool-agnostic**: they describe workflows in terms of categories (data warehouse, notebook, product analytics, etc.) rather than specific products. The `.mcp.json` file pre-configures particular MCP servers, but any other MCP server in the same category also works.
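
One way to picture this is a lookup by category rather than by product. The sketch assumes that `.mcp.json` has a top-level `mcpServers` object keyed by server name; that layout, the lowercase server names, the `example.com` URLs, `CATEGORY_MEMBERS`, and `servers_for` are all illustrative assumptions.

```python
import json

# Assumption: hypothetical table of which server names belong to each category.
CATEGORY_MEMBERS = {
    "data warehouse": {"snowflake", "bigquery", "postgresql"},
    "notebook": {"hex", "jupyter"},
}


def servers_for(category, config_text):
    """Hypothetical helper: list the configured servers that fill a category."""
    # Assumption: servers are stored under a top-level "mcpServers" key.
    servers = json.loads(config_text).get("mcpServers", {})
    members = CATEGORY_MEMBERS.get(category, set())
    return sorted(name for name in servers if name in members)


# Two users with different warehouses; both URLs are made up.
USER_A = '{"mcpServers": {"bigquery": {"url": "https://example.com/a"}}}'
USER_B = '{"mcpServers": {"postgresql": {"url": "https://example.com/b"}}}'

# The request names the same category both times; only the config differs.
print(servers_for("data warehouse", USER_A))  # ['bigquery']
print(servers_for("data warehouse", USER_B))  # ['postgresql']
```

Because the caller names only the category, swapping one warehouse for another changes the configuration and leaves the workflow text untouched.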

## Connectors for this plugin

| Category | Placeholder | Included servers | Other options |
|----------|-------------|-----------------|---------------|
| Data warehouse | `~~data warehouse` | Snowflake\*, Databricks\*, BigQuery, Definite\* | Redshift, PostgreSQL, MySQL |
| Notebook | `~~notebook` | Hex | Jupyter, Deepnote, Observable |
| Product analytics | `~~product analytics` | Amplitude | Mixpanel, Heap |
| Project tracker | `~~project tracker` | Atlassian (Jira/Confluence) | Linear, Asana |

\* Placeholder entry: the MCP server URL is not yet configured.
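
A rough way to spot entries like the starred ones, assuming each server sits under an `mcpServers` key and an unconfigured server has an empty or missing `url` field. That layout, the sample config, its `example.com` URL, and the `unconfigured_servers` helper are hypothetical; the real `.mcp.json` may mark these entries differently.

```python
import json

# Assumption: hypothetical .mcp.json contents; the URL is made up.
SAMPLE_CONFIG = """
{
  "mcpServers": {
    "snowflake": {"url": ""},
    "databricks": {},
    "bigquery": {"url": "https://example.com/mcp"}
  }
}
"""


def unconfigured_servers(config_text):
    """Hypothetical helper: list servers whose URL is empty or missing."""
    servers = json.loads(config_text).get("mcpServers", {})
    # An empty string and a missing key (None) are both falsy.
    return sorted(name for name, entry in servers.items() if not entry.get("url"))


print(unconfigured_servers(SAMPLE_CONFIG))  # ['databricks', 'snowflake']
```

The check assumes every server is reached by URL, so it would also flag an entry that is configured some other way.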
