# Data Analyst Plugin

A data analyst plugin designed primarily for [Cowork](https://claude.com/product/cowork), Anthropic's agentic desktop application, though it also works in Claude Code. It covers SQL queries, data exploration, visualization, dashboards, and insight generation, and it works with any data warehouse, SQL dialect, or analytics stack.

## Installation

```
claude plugin marketplace add anthropics/knowledge-work-plugins
claude plugin install data@knowledge-work-plugins
```

## What It Does

This plugin turns Claude into a data analysis collaborator. It helps you explore datasets, write optimized SQL, build visualizations, create interactive dashboards, and validate analyses before you share them with stakeholders.

### With a Data Warehouse Connection

For the best experience, connect an MCP (Model Context Protocol) server for your data warehouse (e.g., Snowflake, Databricks, BigQuery, or any SQL-compatible database). Once connected, Claude can:

- Query your data warehouse directly
- Explore schemas and table metadata
- Run analyses end-to-end without copy-pasting
- Iterate on queries based on results

### Without a Data Warehouse Connection

Paste SQL results or upload CSV/Excel files for analysis and visualization. Claude can also write SQL queries for you to run manually, then analyze the results you provide.
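
One way a pasted or uploaded CSV can still be queried with SQL is to load it into an in-memory database. This is a minimal sketch using Python's built-in SQLite module, not necessarily how the plugin handles files; the `sales` table, its columns, the sample rows, and the `load_csv` helper are all hypothetical.

```python
import csv
import io
import sqlite3

# Hypothetical export standing in for pasted SQL results or an uploaded CSV file.
CSV_TEXT = """region,revenue
EMEA,120.0
AMER,300.0
EMEA,80.0
"""


def load_csv(conn, table, text):
    """Hypothetical helper: create `table` from the CSV header and insert every row as text."""
    reader = csv.reader(io.StringIO(text))
    header = next(reader)
    # Assumes a trusted header: names are quoted but not otherwise sanitized.
    columns = ", ".join(f'"{name}"' for name in header)
    placeholders = ", ".join("?" for _ in header)
    conn.execute(f'CREATE TABLE "{table}" ({columns})')
    conn.executemany(f'INSERT INTO "{table}" VALUES ({placeholders})', reader)


conn = sqlite3.connect(":memory:")
load_csv(conn, "sales", CSV_TEXT)

# CSV values arrive as text, so cast before aggregating.
totals = conn.execute(
    "SELECT region, SUM(CAST(revenue AS REAL)) FROM sales GROUP BY region ORDER BY region"
).fetchall()
print(totals)  # [('AMER', 300.0), ('EMEA', 200.0)]
```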

## Commands

| Command | Description |
|---------|-------------|
| `/analyze` | Answer data questions, from quick lookups to full analyses |
| `/explore-data` | Profile and explore a dataset to understand its shape, quality, and patterns |
| `/write-query` | Write optimized SQL for your dialect with best practices |
| `/create-viz` | Create publication-quality visualizations with Python |
| `/build-dashboard` | Build interactive HTML dashboards with filters and charts |
| `/validate` | QA an analysis before sharing: methodology, accuracy, and bias checks |

## Skills

| Skill | Description |
|-------|-------------|
| `sql-queries` | SQL best practices across dialects, common patterns, and performance optimization |
| `data-exploration` | Data profiling, quality assessment, and pattern discovery |
| `data-visualization` | Chart selection, Python viz code patterns, and design principles |
| `statistical-analysis` | Descriptive stats, trend analysis, outlier detection, and hypothesis testing |
| `data-validation` | Pre-delivery QA, sanity checks, and documentation standards |
| `interactive-dashboard-builder` | HTML/JS dashboard construction with Chart.js, filters, and styling |

## Example Workflows

### Ad-Hoc Analysis

```
You: /analyze What was our monthly revenue trend for the past 12 months, broken down by product line?

Claude: [Writes SQL query] → [Executes against data warehouse] → [Generates trend chart]
       → [Identifies key patterns: "Product line A grew 23% YoY while B was flat"]
       → [Validates results with sanity checks]
```
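
The core arithmetic of this workflow (monthly totals per product line, year-over-year growth, and a sanity check) might look roughly like the sketch below. The order rows and function names are hypothetical, and YoY is assumed to mean comparing a month with the same month one year earlier.

```python
import math
from collections import defaultdict
from datetime import date

# Hypothetical orders: (order_date, product_line, revenue).
orders = [
    (date(2023, 1, 10), "A", 100.0),
    (date(2024, 1, 5), "A", 80.0),
    (date(2024, 1, 20), "A", 45.0),
    (date(2023, 1, 15), "B", 50.0),
    (date(2024, 1, 12), "B", 50.0),
]


def monthly_revenue(rows):
    """Hypothetical helper: sum revenue per (product_line, year, month)."""
    totals = defaultdict(float)
    for day, line, revenue in rows:
        totals[(line, day.year, day.month)] += revenue
    return dict(totals)


def yoy_growth(totals, line, year, month):
    """Hypothetical helper: growth vs. the same month last year, or None without a baseline."""
    prior = totals.get((line, year - 1, month))
    if not prior:
        return None
    return totals.get((line, year, month), 0.0) / prior - 1


totals = monthly_revenue(orders)

# Sanity check: aggregation must neither drop nor double-count revenue.
assert math.isclose(sum(totals.values()), sum(revenue for _, _, revenue in orders))

print(f"A: {yoy_growth(totals, 'A', 2024, 1):+.0%}")  # A: +25%
print(f"B: {yoy_growth(totals, 'B', 2024, 1):+.0%}")  # B: +0%
```

Under this definition, YoY figures for a 12-month trend need 24 months of data, since each month is compared with the prior year.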

### Data Exploration

```
You: /explore-data users table

Claude: [Profiles table: 2.3M rows, 47 columns]
       → [Reports: created_at has 0.2% nulls, email values are 99.8% distinct]
       → [Flags: status column has unexpected value "UNKNOWN" in 340 rows]
       → [Suggests: "High-value dimensions to explore: plan_type, signup_source, country"]
```
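
The per-column checks in this example (null rate, share of distinct values, unexpected categories) can be sketched as follows. The sample rows, the set of expected `status` values, and the `profile_column` helper are hypothetical.

```python
from collections import Counter

# Hypothetical rows from a users table; None represents SQL NULL.
users = [
    {"created_at": "2024-01-05", "email": "a@example.com", "status": "active"},
    {"created_at": "2024-01-09", "email": "b@example.com", "status": "active"},
    {"created_at": None, "email": "c@example.com", "status": "churned"},
    {"created_at": "2024-02-01", "email": "c@example.com", "status": "UNKNOWN"},
]


def profile_column(rows, column, expected=None):
    """Hypothetical helper: summarize nulls, distinctness, and unexpected values."""
    values = [row.get(column) for row in rows]
    present = [value for value in values if value is not None]
    report = {
        # Share of all rows where the column is NULL.
        "null_rate": (len(values) - len(present)) / len(values) if values else 0.0,
        # Distinct values as a share of all rows (distinct / total).
        "distinct_ratio": len(set(present)) / len(values) if values else 0.0,
    }
    if expected is not None:
        # Count each value that falls outside the expected set.
        report["unexpected"] = dict(Counter(v for v in present if v not in expected))
    return report


print(profile_column(users, "created_at")["null_rate"])  # 0.25
print(profile_column(users, "email")["distinct_ratio"])  # 0.75
print(profile_column(users, "status", {"active", "churned"})["unexpected"])  # {'UNKNOWN': 1}
```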

### Query Writing

```
You: /write-query I need a cohort retention analysis -- users grouped by signup month,
     showing what % are still active 1, 3, 6, and 12 months later. We use Snowflake.

Claude: [Writes optimized Snowflake SQL with CTEs]
       → [Adds comments explaining each step]
       → [Includes performance notes about partition pruning]
```
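
A minimal sketch of a CTE-based cohort retention query, written for SQLite instead of Snowflake so that it runs locally. The `users` and `activity` tables and their rows are hypothetical, and "active N months later" is assumed to mean at least one event in the Nth calendar month after the signup month.

```python
import sqlite3

conn = sqlite3.connect(":memory:")
# Hypothetical schema and sample data.
conn.executescript("""
CREATE TABLE users (user_id INTEGER, signup_date TEXT);
CREATE TABLE activity (user_id INTEGER, event_date TEXT);
INSERT INTO users VALUES (1, '2024-01-05'), (2, '2024-01-20'), (3, '2024-02-10');
INSERT INTO activity VALUES
    (1, '2024-02-03'), (1, '2024-02-17'), (1, '2024-04-01'),
    (2, '2024-02-28'), (3, '2024-05-02');
""")

RETENTION_SQL = """
WITH cohorts AS (
    -- Assign each user a signup month and a numeric month index.
    SELECT user_id,
           strftime('%Y-%m', signup_date) AS cohort,
           CAST(strftime('%Y', signup_date) AS INTEGER) * 12
             + CAST(strftime('%m', signup_date) AS INTEGER) AS signup_idx
    FROM users
),
sizes AS (
    -- Denominator: number of users in each cohort.
    SELECT cohort, COUNT(*) AS cohort_size FROM cohorts GROUP BY cohort
),
offsets AS (
    -- One row per user per active month; DISTINCT avoids double-counting events.
    SELECT DISTINCT c.cohort, c.user_id,
           CAST(strftime('%Y', a.event_date) AS INTEGER) * 12
             + CAST(strftime('%m', a.event_date) AS INTEGER) - c.signup_idx AS month_offset
    FROM cohorts c
    JOIN activity a ON a.user_id = c.user_id
)
SELECT s.cohort, o.month_offset, 100.0 * COUNT(*) / s.cohort_size AS pct_active
FROM offsets o
JOIN sizes s ON s.cohort = o.cohort
WHERE o.month_offset IN (1, 3, 6, 12)
GROUP BY s.cohort, o.month_offset, s.cohort_size
ORDER BY s.cohort, o.month_offset
"""

retention = conn.execute(RETENTION_SQL).fetchall()
print(retention)  # [('2024-01', 1, 100.0), ('2024-01', 3, 50.0), ('2024-02', 3, 100.0)]
```

Cohort and offset pairs with no active users are omitted rather than reported as 0%. In Snowflake, `DATE_TRUNC` and `DATEDIFF` would typically replace the `strftime` arithmetic.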

### Dashboard Building

```
You: /build-dashboard Create a sales dashboard with monthly revenue, top products,
     and regional breakdown. Here's the data: [pastes CSV]

Claude: [Generates self-contained HTML file]
       → [Includes interactive Chart.js visualizations]
       → [Adds dropdown filters for region and time period]
       → [Opens in browser for review]
```
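
A stripped-down sketch of this pattern: embed the data in a single HTML page, draw a Chart.js chart, and redraw it when a dropdown changes. It covers only the region filter. The sample rows, element IDs, and `build_dashboard` helper are hypothetical, and loading Chart.js from the jsDelivr CDN is an assumption (a fully offline file would inline the library instead).

```python
import json

# Hypothetical sales rows, e.g. parsed from the pasted CSV.
sales = [
    {"month": "2024-01", "region": "EMEA", "revenue": 120},
    {"month": "2024-01", "region": "AMER", "revenue": 300},
    {"month": "2024-02", "region": "EMEA", "revenue": 80},
]

# Assumption: Chart.js is loaded from a CDN rather than inlined.
TEMPLATE = """<!DOCTYPE html>
<html>
<head>
  <meta charset="utf-8">
  <title>Sales dashboard</title>
  <script src="https://cdn.jsdelivr.net/npm/chart.js"></script>
</head>
<body>
  <select id="region"></select>
  <canvas id="revenue"></canvas>
  <script>
    const rows = __DATA__;
    const months = [...new Set(rows.map(r => r.month))].sort();
    const select = document.getElementById("region");
    for (const name of ["All", ...new Set(rows.map(r => r.region))]) {
      select.add(new Option(name, name));
    }
    // Sum revenue per month for the selected region.
    const totals = region => months.map(m => rows
      .filter(r => r.month === m && (region === "All" || r.region === region))
      .reduce((sum, r) => sum + r.revenue, 0));
    const chart = new Chart(document.getElementById("revenue"), {
      type: "bar",
      data: { labels: months, datasets: [{ label: "Revenue", data: totals("All") }] },
    });
    // Redraw the chart when the filter changes.
    select.addEventListener("change", () => {
      chart.data.datasets[0].data = totals(select.value);
      chart.update();
    });
  </script>
</body>
</html>
"""


def build_dashboard(rows):
    """Hypothetical helper: return the HTML page with `rows` embedded as JSON."""
    # Escape "</" so a data value cannot close the surrounding <script> tag.
    payload = json.dumps(rows).replace("</", "<\\/")
    return TEMPLATE.replace("__DATA__", payload)


html = build_dashboard(sales)
```

Saving `html` to a `.html` file and opening it in a browser shows the chart; because the data is embedded, no server is needed.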

### Pre-Share Validation

```
You: /validate [shares analysis document]

Claude: [Reviews methodology] → [Checks for survivorship bias in churn analysis]
       → [Verifies aggregation logic] → [Flags: "Denominator excludes trial users
          which could overstate conversion rate by ~5pp"]
       → [Confidence: "Ready to share with noted caveat"]
```
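
To see how a narrowed denominator inflates a rate, here is a small worked example. The counts are hypothetical, chosen only to produce a gap of about five percentage points, and it assumes the conversion count stays the same whichever denominator is used.

```python
def conversion_rate(conversions, population):
    """Hypothetical helper: fraction of the population that converted."""
    return conversions / population


# Hypothetical counts.
conversions = 200
non_trial_users = 800
trial_users = 200

reported = conversion_rate(conversions, non_trial_users)  # trial users excluded
corrected = conversion_rate(conversions, non_trial_users + trial_users)  # all users
overstatement_pp = (reported - corrected) * 100  # gap in percentage points

print(f"{reported:.0%} vs {corrected:.0%}: +{overstatement_pp:.1f}pp")  # 25% vs 20%: +5.0pp
```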

## Connecting Your Data Stack

> If you see unfamiliar placeholders or need to check which tools are connected, see [CONNECTORS.md](CONNECTORS.md).

This plugin works best when connected to your data infrastructure. Add MCP servers for:

- **Data Warehouse**: Snowflake, Databricks, BigQuery, Definite, or any SQL-compatible database
- **Analytics/BI**: Amplitude, Looker, Tableau, or similar
- **Notebooks**: Jupyter, Hex, or similar
- **Spreadsheets**: Google Sheets, Excel
- **Data Orchestration**: Airflow, dbt, Dagster, Prefect
- **Data Ingestion**: Fivetran, Airbyte, Stitch

To enable direct data access, configure these MCP servers in your `.mcp.json` file or in your Claude Code settings.
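
A minimal sketch of adding a server entry to `.mcp.json`, assuming the common layout where servers live under a top-level `mcpServers` key. The server name, command, arguments, environment variable, and `add_mcp_server` helper are hypothetical placeholders; use the values from your MCP server's own documentation.

```python
import json
from pathlib import Path


def add_mcp_server(config, name, entry):
    """Hypothetical helper: return a copy of `config` with one more server entry."""
    servers = dict(config.get("mcpServers", {}))  # assumed top-level key
    if name in servers:
        raise ValueError(f"server {name!r} is already configured")
    servers[name] = entry
    return {**config, "mcpServers": servers}


# Start from the existing file, if any, so other servers are preserved.
path = Path(".mcp.json")
existing = json.loads(path.read_text(encoding="utf-8")) if path.exists() else {}

# Placeholder values: replace with your server's real command, arguments, and variables.
warehouse = {
    "command": "my-warehouse-mcp-server",
    "args": ["example-arg"],
    "env": {"WAREHOUSE_ACCOUNT": "your-account-id"},
}

updated = add_mcp_server(existing, "my-warehouse", warehouse)

# Print for review instead of overwriting the file.
print(json.dumps(updated, indent=2))
```

Avoid writing credentials directly into a `.mcp.json` file that is committed to version control.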
